# Content policy enforcement with Claude

Turn a written content policy into rules a program can enforce.

## The problem

Content moderation is the process of checking content against a written policy before it
goes out, then deciding what happens to it: publish it, reject it, or send it to a human
reviewer. The content can come from anywhere. Users post comments, sellers create
listings, advertisers submit creatives, and your own marketing team drafts campaigns that
legal has to clear. The policy is a document written in plain English by a policy, legal,
or brand team. The content arrives continuously, often at volumes no human team can keep
up with.

The review has real constraints. Decisions have to be consistent: two identical
submissions can't get different answers. Rejections have to be explainable, because
submitters appeal and regulators ask. And the policy keeps changing (a new state
regulation, a new category of scam), so whatever enforces it has to change safely too.

## The usual approach

The natural first build with an LLM is to put the entire policy document in a prompt,
append the content, and ask for a verdict. It's a fine prototype, and it works in a demo.
At production volume it runs into all three constraints. The same content can get
different verdicts on different runs. The explanation for a rejection is whatever prose
the model happened to generate, which no reviewer can check line by line. And a policy
change is just a prompt edit: there is nothing to review, diff, or roll back, and every
past decision was made under a version of the prompt nobody recorded.
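
A minimal sketch of that first build makes the gaps visible. `build_prompt`, `moderate`,
the prompt wording, and the reply format are all hypothetical, and `call_model` stands in
for whichever LLM client you use.

```python
from typing import Callable


def build_prompt(policy: str, content: str) -> str:
    """Pack the whole policy and one submission into a single prompt (hypothetical wording)."""
    return (
        f"<policy>\n{policy}\n</policy>\n\n"
        f"<content>\n{content}\n</content>\n\n"
        "Answer publish, reject, or review on the first line, then explain why."
    )


def moderate(
    policy: str, content: str, call_model: Callable[[str], str]
) -> tuple[str, str]:
    """Return (verdict, explanation), both taken directly from the model's reply."""
    reply = call_model(build_prompt(policy, content))
    # Assumption: the model puts the verdict on line one and free-form prose after it.
    verdict, _, explanation = reply.partition("\n")
    return verdict.strip().lower(), explanation.strip()
```

The return value carries no rule ID and no policy version, so a rejection can't be traced
back to the clause or the prompt text that produced it.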

## What this cookbook does instead

Claude runs in exactly two places, the compiler and the extractor, and neither one
decides the verdict:

![Architecture: authoring compiles policy prose into a validated, versioned ruleset; runtime extracts typed fields from each submission and a pure-function rule engine produces the verdict](images/architecture.png)

- The **compiler** turns each policy clause into rules over a field schema you define.
  A static validator checks every rule against the schema and sends problems back to
  Claude to fix. Clauses that need judgment ("no one who looks under 25") become judged
  fields that get answered during extraction. Clauses that can't be checked at all are
  listed as uncompilable instead of quietly dropped.
- The **extractor** reads each submission, text and image, into typed fields with one
  API call. That call is the entire per-review cost.
- The **engine** is about 200 lines of plain Python with no model calls. It applies the
  rules to the fields and produces the verdict, with a trace showing which rules fired
  and why. Same inputs, same verdict, every time. Rules can be scoped to placement
  ("only in New Jersey"), and when the model couldn't determine something a rule needs,
  the submission goes to human review instead of getting a guess. Re-checking content
  under a different placement or a new ruleset version needs no API call, as long as the
  rules only use fields that were already extracted.
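
The two model-free pieces, the static validator and the engine, can be sketched in a few
dozen lines. The schema, the `Rule` shape, the operators, the "most severe action wins"
tie-break, and both sample rules are assumptions made for illustration; the real rule
language lives in `engine.py` and the guide. `None` stands for a field the extractor
couldn't determine.

```python
from dataclasses import dataclass

# Hypothetical schema: field name -> type. looks_under_25 plays the role of a judged field.
SCHEMA = {"product": str, "has_disclaimer": bool, "looks_under_25": bool}
OPS = {"eq": lambda a, b: a == b, "ne": lambda a, b: a != b}
SEVERITY = {"publish": 0, "review": 1, "reject": 2}  # assumption: most severe action wins


@dataclass(frozen=True)
class Rule:
    id: str
    when: tuple  # (field, op, value) conditions; all must hold for the rule to fire
    action: str  # "review" or "reject"
    placements: frozenset = frozenset()  # empty means the rule applies everywhere


def validate(rule: Rule, schema: dict) -> list[str]:
    """Static check against the schema; the messages could be sent back to the compiler."""
    problems = []
    if rule.action not in ("review", "reject"):
        problems.append(f"{rule.id}: unknown action {rule.action!r}")
    for name, op, value in rule.when:
        if name not in schema:
            problems.append(f"{rule.id}: unknown field {name!r}")
        elif not isinstance(value, schema[name]):
            problems.append(f"{rule.id}: {name} expects {schema[name].__name__}")
        if op not in OPS:
            problems.append(f"{rule.id}: unknown operator {op!r}")
    return problems


def check(rule: Rule, fields: dict):
    """Three-valued AND: True, False, or None when a needed field is undetermined."""
    results = [
        None if fields.get(name) is None else OPS[op](fields[name], value)
        for name, op, value in rule.when
    ]
    if False in results:
        return False  # one failed condition settles it, even if others are unknown
    return None if None in results else True


def evaluate(rules: list, fields: dict, placement: str) -> tuple[str, list]:
    """Pure function: the same rules, fields, and placement give the same verdict."""
    verdict, trace = "publish", []
    for rule in rules:
        if rule.placements and placement not in rule.placements:
            continue  # scoped to other placements
        outcome = check(rule, fields)
        if outcome is False:
            continue
        action = rule.action if outcome else "review"  # undetermined goes to a human
        seen = {name: fields.get(name) for name, _, _ in rule.when}
        trace.append((rule.id, action, seen))
        verdict = max(verdict, action, key=SEVERITY.get)
    return verdict, trace


# Hypothetical rules and one extracted submission.
RULES = [
    Rule("young-model", (("product", "eq", "alcohol"), ("looks_under_25", "eq", True)), "reject"),
    Rule(
        "nj-disclaimer",
        (("product", "eq", "alcohol"), ("has_disclaimer", "eq", False)),
        "reject",
        frozenset({"NJ"}),
    ),
]
fields = {"product": "alcohol", "has_disclaimer": False, "looks_under_25": None}
print(evaluate(RULES, fields, "NY")[0])  # review: looks_under_25 is undetermined
print(evaluate(RULES, fields, "NJ")[0])  # reject: the NJ-only rule also fires
```

Both calls reuse one `fields` dict, so changing the placement only reruns `evaluate`.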

Start with **[guide.ipynb](guide.ipynb)**. It is fully executed, so you can read the
outputs without running anything.

## What's in here

The pattern isn't tied to any one kind of content. It fits anywhere content gets checked
against a written policy: product listings, ad creatives, comments and reviews, job
postings, seller profiles, video and podcast metadata, marketing copy going through
legal or brand review. The cookbook works through three of these end to end:

| Path | What it is |
|---|---|
| `guide.ipynb` | The cookbook: schema, rule language, engine, compiler, LLM assertions, extraction, adding rules from plain English, domain swap, evaluation |
| `engine.py`, `pipeline.py` | The rule engine and the two Claude stages; the guide imports them and shows the interesting parts |
| `data/ad_creatives/` | The worked example: schema, policy document, a hand-written reference ruleset, labeled samples, and synthetic creative images (`build_creatives.py` regenerates them) |
| `data/product_listings/` | Second domain: marketplace listings (counterfeits, medical claims, off-platform payment, seller-tier rules) |
| `data/ugc/` | Third domain: comments and reviews (harassment, PII, spam) |
| `evaluation/run_eval.py` | Runs the whole pipeline against the labeled samples in all three domains |

All companies and brands in the data are made up, and the creative images are generated
with Pillow, so the ground-truth labels are correct by construction and nothing here
resembles a real advertiser.
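
One way to get labels that are correct by construction is to derive the content and its
label from the same spec. This is a sketch of that idea, not the code in
`build_creatives.py`: `CreativeSpec`, `build_sample`, the brand, and the disclaimer text
are hypothetical, and the image-drawing step is left out.

```python
from dataclasses import dataclass


@dataclass(frozen=True)
class CreativeSpec:
    """Hypothetical description of one synthetic creative."""

    brand: str
    headline: str
    has_disclaimer: bool


def build_sample(spec: CreativeSpec) -> dict:
    """Produce the text to render and the ground-truth label from a single source."""
    lines = [spec.brand, spec.headline]
    if spec.has_disclaimer:
        lines.append("Terms apply.")  # hypothetical disclaimer text
    # The label reads the same flag that controls the text, so the two always agree.
    return {"lines": lines, "labels": {"has_disclaimer": spec.has_disclaimer}}


sample = build_sample(CreativeSpec("Example Brand", "Summer sale", has_disclaimer=False))
```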

## How well it works

On the 22 labeled samples across the three domains, the pipeline gets 21 decisions right.
The one miss is a genuinely borderline comment: a new account links to their own blog,
which may or may not count as promotional. The notebook walks through why the miss happens
and how to fix it by sharpening one field description in the schema, leaving the rules and
the engine unchanged.
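
As a rough illustration of that kind of fix, assume field descriptions are passed to the
extractor as part of its prompt. The field name, both descriptions, the rule tuple, and
`extraction_prompt` are hypothetical, and the notebook's actual wording may differ.

```python
# Hypothetical schema (field name -> description) and a rule that depends on it.
SCHEMA_V1 = {"is_promotional": "True if the comment promotes something."}
RULES = [("is_promotional", True, "reject")]  # (field, value that triggers, action)

# Only the description changes; the field name the rule refers to stays the same.
SCHEMA_V2 = {
    **SCHEMA_V1,
    "is_promotional": (
        "True if the comment's main purpose is to send readers to the author's own site. "
        "False if a link only supports an on-topic reply."
    ),
}


def extraction_prompt(schema: dict, content: str) -> str:
    """Assumption: the extractor is shown each field name with its description."""
    field_list = "\n".join(f"- {name}: {desc}" for name, desc in schema.items())
    return f"Fill in these fields:\n{field_list}\n\nContent:\n{content}"
```

`RULES` is valid against both schemas. The description does change what the extractor is
asked, so affected samples need a fresh extraction call before the new wording shows up in
their verdicts.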

## Run it

```bash
# from the repo root (or standalone: pip install anthropic python-dotenv)
uv sync --all-extras
# from capabilities/content_moderation/, runs the full 22-sample evaluation:
python evaluation/run_eval.py
```

The notebook's own evaluation cell runs 2 samples per domain by default to keep it cheap;
set `RUN_FULL_EVAL=1` for the full table. A default notebook run takes about 10 to 15
minutes and costs on the order of a dollar.
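
A toggle like this usually amounts to a single environment check. The sketch assumes
samples are grouped by domain and that the first two of each are kept; `select_samples` is
a hypothetical name, and the notebook may pick its subset differently.

```python
import os


def select_samples(samples_by_domain: dict, per_domain: int = 2) -> dict:
    """Hypothetical helper: keep every sample if RUN_FULL_EVAL=1, else a few per domain."""
    full = os.environ.get("RUN_FULL_EVAL") == "1"
    return {
        domain: list(samples) if full else list(samples)[:per_domain]
        for domain, samples in samples_by_domain.items()
    }
```

With three domains, the default covers 6 of the 22 samples.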

## When to use this

It fits when the policy is yours and changes often, when verdicts have to be explained to
submitters or auditors, when the same content gets re-checked across placements or policy
versions, and when the people who own the policy aren't engineers.

It's the wrong tool for standard single-category detection like CSAM or violence, where
dedicated classifiers are the right choice. And it's overkill for one-off classification
with no policy-change story, where a single classification prompt does the job.
