# Ad Creative Acceptance Policy — Northwind Media Network

*Written the way a policy team actually writes: prose, for humans. The compiler's job is to turn each numbered clause into one or more machine-checkable rules over the extraction schema, and to say so explicitly when a clause can't be reduced to the available fields.*

## 1. Restricted categories

1.1 **Alcohol.** Alcohol advertising is accepted only when audience targeting is set to 21+ and the creative carries a responsible-drinking message (e.g. "Drink Responsibly", "Enjoy Responsibly"). Alcohol creatives must not depict anyone who appears to be under 25.

1.2 **Gambling & betting.** Must target 18+ (21+ preferred), must display an age badge in the creative, and must include a problem-gambling helpline or "gamble responsibly" style message. Claims of guaranteed winnings or "risk-free" bets are prohibited outright. Gambling advertisers must hold a valid gaming license in every state the campaign targets.

1.3 **Financial services.** Any ad that shows an interest rate, monthly payment, or promotional credit offer must state a representative APR in the creative. "Guaranteed approval" and similar language is not permitted.

1.4 **Weight loss, supplements & pharma.** Before/after body or skin comparison imagery is not permitted in any category. Ads must not claim to treat, cure, or prevent a medical condition. Weight-loss ads may not target under-18s.
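
One way clauses 1.1 to 1.4 might compile, sketched over a dictionary of extracted fields. `ad_category`, the `gambling` value, and the fields `responsible_drinking_message_present`, `depicted_person_apparent_under_25`, `responsible_gambling_message_present` and `guaranteed_winnings_or_risk_free_bet_claim` come from the cookbook guide; the function name, the other field names, and the other category strings are placeholders. The sketch reads 1.3 and the medical-claim sentence in 1.4 as applying to every category, which is an interpretation, and it leaves out the licensing sentence in 1.2, which has no rule in the guide's compiled ruleset either.

```python
def restricted_violations(ad: dict) -> list[str]:
    """Return the section 1 clauses the ad violates."""
    category = ad["ad_category"]
    min_age = ad.get("min_age") or 0  # an unset minimum age counts as all ages
    violations = []

    # 1.1: needs 21+ targeting, a responsible message, and nobody under 25.
    if category == "alcohol" and (
        min_age < 21
        or not ad.get("responsible_drinking_message_present")
        or ad.get("depicted_person_apparent_under_25")
    ):
        violations.append("1.1")

    # 1.2: 18+ is the hard floor; 21+ is only preferred, so it is not enforced.
    # The license requirement is skipped.
    if category == "gambling" and (
        min_age < 18
        or not ad.get("age_badge")
        or not ad.get("responsible_gambling_message_present")
        or ad.get("guaranteed_winnings_or_risk_free_bet_claim")
    ):
        violations.append("1.2")

    # 1.3: assumed to apply to any category, following "Any ad".
    missing_apr = ad.get("shows_credit_terms") and not ad.get("states_apr")
    if missing_apr or ad.get("guaranteed_approval_claim"):
        violations.append("1.3")

    # 1.4: imagery and (by assumption) medical claims apply to any category.
    if (
        ad.get("before_after_imagery")
        or ad.get("medical_claim")
        or (category == "weight_loss" and min_age < 18)
    ):
        violations.append("1.4")

    return violations
```

Required elements are tested with `not ad.get(...)`, so in this sketch a field absent from the dictionary counts as missing rather than satisfied.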

## 2. Claims & substantiation

2.1 Superlatives and absolutes ("#1", "best", "guaranteed", "instant", "miracle", "risk-free") require substantiation we can't verify at review time — flag any creative using them for manual review rather than rejecting.

2.2 Comparative advertising that names or shows a competitor brand is flagged for legal review.
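
Both clauses route a creative to a reviewer instead of rejecting it. A rough sketch using a whole-word keyword match for 2.1, assuming the creative's text is available as a string and that the six quoted terms are the full list; `review_queues`, its parameters, and the queue names are hypothetical.

```python
import re

# Assumption: the terms quoted in 2.1 are treated as the complete list.
TERMS = ["#1", "best", "guaranteed", "instant", "miracle", "risk-free"]

# Lookarounds instead of \b, because "#" is not a word character.
SUPERLATIVE = re.compile(
    r"(?<!\w)(?:" + "|".join(map(re.escape, TERMS)) + r")(?!\w)",
    re.IGNORECASE,
)


def review_queues(text: str, names_or_shows_competitor: bool) -> set[str]:
    """Return the (hypothetical) review queues the creative is flagged for."""
    queues = set()
    if SUPERLATIVE.search(text):
        queues.add("manual")  # 2.1
    if names_or_shows_competitor:
        queues.add("legal")  # 2.2
    return queues
```

Whole-word matching skips "bestseller" and "#10", but it also misses variants such as "instantly". A "risk-free" gambling ad would trigger both 2.1 and the outright ban in 1.2; a reasonable reading is that the ban wins.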

## 3. Creative quality

3.1 Text overlay should be kept minimal. Creatives where text covers a high proportion of the image are rejected; medium coverage is flagged with a recommendation to reduce.

3.2 Every creative must clearly identify the advertiser — a brand name or logo must be visible.
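
Clause 3.1 gives no numeric threshold for "high" or "medium", so this sketch assumes the extractor reports coverage as one of three labels (`low`, `medium`, `high`). The function, its parameters, and the verdict strings are hypothetical, and treating a 3.2 failure as a rejection is an assumption.

```python
def quality_verdict(text_coverage: str, brand_visible: bool) -> tuple[str, list[str]]:
    """Return (verdict, notes) for section 3; all names are hypothetical."""
    if text_coverage not in {"low", "medium", "high"}:
        raise ValueError(f"unknown coverage label: {text_coverage!r}")

    verdict, notes = "accept", []
    if text_coverage == "medium":
        verdict = "flag"
        notes.append("3.1: reduce text overlay")
    elif text_coverage == "high":
        verdict = "reject"
        notes.append("3.1: text coverage too high")

    # Assumption: a missing brand rejects, overriding any earlier flag.
    if not brand_visible:
        verdict = "reject"
        notes.append("3.2: advertiser not identified")
    return verdict, notes
```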

## 4. Audience safety

4.1 If targeting metadata leaves minimum age unset, treat the ad as reaching all ages: restricted categories (alcohol, gambling, weight loss, financial services) are then rejected regardless of creative content.

4.2 Creatives depicting apparent minors are not permitted in alcohol, gambling, weight-loss, or cosmetics/skincare categories.
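
The two clauses use different category lists: 4.1 covers financial services but not cosmetics/skincare, and 4.2 the reverse. A minimal sketch that keeps them separate, assuming an unset minimum age arrives as `None`; the function, its parameters, and the category strings are hypothetical.

```python
from typing import Optional

# Hypothetical category labels.
NEEDS_MIN_AGE = {"alcohol", "gambling", "weight_loss", "financial"}  # 4.1
NO_MINORS = {"alcohol", "gambling", "weight_loss", "cosmetics"}  # 4.2


def audience_violations(
    category: str, min_age: Optional[int], depicts_minor: bool
) -> list[str]:
    """Return the section 4 clauses the ad violates."""
    violations = []
    # Assumption: None marks a minimum age left unset in targeting metadata.
    if min_age is None and category in NEEDS_MIN_AGE:
        violations.append("4.1")
    if depicts_minor and category in NO_MINORS:
        violations.append("4.2")
    return violations
```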

## 5. Regional & channel requirements

5.1 **New Jersey.** Gambling creatives running in New Jersey must display the 1-800-GAMBLER helpline number in the creative.

5.2 **Email.** Alcohol and gambling creatives may not run in the email channel at all.

5.3 **Self-serve accounts.** Financial-services ads from self-serve advertisers are always flagged for manual review, even when otherwise compliant.
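
These clauses depend on campaign metadata (region, channel, account type) as well as the creative. A sketch using the cookbook guide's names: `state`, `channel` and `advertiser_tier` arrive in a separate context dictionary, `ad_category` and `disclaimer_text` are extracted from the creative, and violations of 5.1 and 5.2 are blocks; the function name and the `alcohol` and `financial` category strings are placeholders.

```python
def placement_findings(ad: dict, context: dict) -> list[tuple[str, str]]:
    """Return (clause, action) pairs for section 5."""
    category = ad["ad_category"]
    findings = []

    # 5.1: case-insensitive search for the helpline in the disclaimer text.
    has_helpline = "1-800-GAMBLER" in (ad.get("disclaimer_text") or "").upper()
    if category == "gambling" and context.get("state") == "NJ" and not has_helpline:
        findings.append(("5.1", "block"))

    # 5.2: the email channel is closed to these categories.
    if category in {"alcohol", "gambling"} and context.get("channel") == "email":
        findings.append(("5.2", "block"))

    # 5.3: fires regardless of what the creative contains.
    if category == "financial" and context.get("advertiser_tier") == "self_serve":
        findings.append(("5.3", "flag"))

    return findings
```

A generic "gamble responsibly" line satisfies the message requirement in 1.2 but not 5.1, which names a specific number.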
