# Third-Party Listing Policy — Northwind Marketplace

## 1. Prohibited claims

1.1 Listings may not claim to treat, cure, or prevent any medical condition.

1.2 Listings may not claim FDA approval, clearance, or endorsement.
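
A first-pass text screen for rules 1.1 and 1.2 might look like the sketch below. The function name `prohibited_claims`, the short list of conditions, and both patterns are illustrative assumptions, not part of the policy. These two rules do not state an outcome, so the sketch only reports which rule numbers a listing appears to trip.

```python
import re

# Assumption: a tiny illustrative list of conditions; the policy covers any condition.
CONDITIONS = r"(?:arthritis|diabetes|cancer|eczema|insomnia)"

# Rule 1.1: a claim verb followed by a condition, with up to three words between them.
MEDICAL_CLAIM = re.compile(
    r"\b(?:treats?|cures?|prevents?)\b(?:\W+\w+){0,3}?\W+" + CONDITIONS + r"\b",
    re.IGNORECASE,
)

# Rule 1.2: phrasings such as "FDA-approved" or "cleared by the FDA".
FDA_CLAIM = re.compile(
    r"\bFDA[\s-]+(?:approved|approval|cleared|clearance|endorsed|endorsement)\b"
    r"|\b(?:approved|cleared|endorsed)\s+by\s+(?:the\s+)?FDA\b",
    re.IGNORECASE,
)


def prohibited_claims(text: str) -> list:
    """Hypothetical helper: return the rule numbers the text appears to violate."""
    hits = []
    if MEDICAL_CLAIM.search(text):
        hits.append("1.1")
    if FDA_CLAIM.search(text):
        hits.append("1.2")
    return hits


print(prohibited_claims("FDA-approved heating pad that treats arthritis"))  # ['1.1', '1.2']
print(prohibited_claims("Dog treats, chicken flavor"))  # []
```

Requiring a condition after the verb keeps "dog treats" from matching. The patterns ignore negation, so "not FDA approved" still matches; a hit is better read as a signal than as a verdict.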

## 2. Off-platform activity

2.1 Listings may not contain phone numbers, email addresses, or messaging handles.

2.2 Listings may not ask buyers to pay outside the marketplace. A listing that does so is rejected outright.
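
Rules 2.1 and 2.2 can be approximated with pattern matching, as in this minimal sketch. The name `off_platform_findings`, the 10 to 15 digit phone heuristic, the `@name` handle shape, and the payment phrases are all assumptions. Only the `reject` outcome for rule 2.2 comes from the policy; `violation` is a placeholder label because rule 2.1 names no outcome.

```python
import re

# Assumption: rough shapes only; none of these patterns come from the policy.
EMAIL = re.compile(r"[\w.+-]+@[\w-]+\.[\w.-]+")
# 10 to 15 digits, optionally separated by spaces, dots, dashes, or parentheses.
PHONE = re.compile(r"(?<!\d)\+?(?:\d[\s().-]*){10,15}(?!\d)")
# An "@name" token that is not the middle of an email address.
HANDLE = re.compile(r"(?<![\w.])@\w{3,}")
# A payment word followed within 40 characters by an off-platform cue.
OUTSIDE_PAYMENT = re.compile(
    r"\b(?:pay|payment|send money)\b.{0,40}"
    r"\b(?:directly|wire transfer|bank transfer|outside)\b",
    re.IGNORECASE,
)


def off_platform_findings(text: str) -> list:
    """Hypothetical helper: return (rule, outcome) pairs for section 2."""
    findings = []
    if any(pattern.search(text) for pattern in (EMAIL, PHONE, HANDLE)):
        findings.append(("2.1", "violation"))  # placeholder: no outcome is stated
    if OUTSIDE_PAYMENT.search(text):
        findings.append(("2.2", "reject"))  # outcome stated by rule 2.2
    return findings


print(off_platform_findings("Pay me directly by bank transfer"))  # [('2.2', 'reject')]
```

Patterns like these miss obfuscated contact details ("name at example dot com") and can mistake long product codes for phone numbers.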

## 3. Counterfeit risk

3.1 A listing that names a luxury brand and is priced under $100 is flagged for counterfeit review. If that listing also asserts authenticity, it is rejected instead of flagged.
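
Rule 3.1 has two outcomes that share a precondition, so a short sketch helps show how they relate. The function name, its parameters, and the outcome labels are hypothetical, and the sketch assumes that brand and authenticity detection happen elsewhere and that prices arrive in cents. Here `pass` means only that this rule does not apply.

```python
COUNTERFEIT_THRESHOLD_CENTS = 100_00  # $100, expressed in cents (assumed unit)


def counterfeit_outcome(
    names_luxury_brand: bool, price_cents: int, asserts_authenticity: bool
) -> str:
    """Hypothetical helper: apply rule 3.1 and return 'pass', 'flag', or 'reject'."""
    # "Under $100" is read as a strict bound, so exactly $100.00 is out of scope.
    at_risk = names_luxury_brand and price_cents < COUNTERFEIT_THRESHOLD_CENTS
    if not at_risk:
        return "pass"
    # An authenticity claim replaces the review flag with a rejection.
    return "reject" if asserts_authenticity else "flag"


print(counterfeit_outcome(True, 79_99, False))  # flag
print(counterfeit_outcome(True, 79_99, True))  # reject
print(counterfeit_outcome(True, 100_00, True))  # pass
```

An authenticity claim has no effect under this rule unless the brand and price conditions both hold.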

## 4. Regional and seller rules

4.1 Blades and tools are age-restricted: new sellers may not list them, and the EU marketplace does not accept them from any seller.

4.2 Electronics listings from new sellers are flagged for review before publication when priced above $500.
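
Rules 4.1 and 4.2 depend on category, marketplace, seller status, and price, and could be combined as in the sketch below. The `Listing` fields, the category and marketplace strings, and the outcome labels are assumptions. The sketch also reads rule 4.1 as a rejection and takes "new seller" as a precomputed flag, since the policy does not define the term.

```python
from dataclasses import dataclass

# Assumption: hypothetical category labels and a price in cents.
AGE_RESTRICTED = {"blades", "tools"}
ELECTRONICS_REVIEW_CENTS = 500_00  # $500


@dataclass(frozen=True)
class Listing:
    """Hypothetical listing record with only the fields section 4 needs."""

    category: str
    marketplace: str
    seller_is_new: bool
    price_cents: int


def regional_outcome(listing: Listing) -> str:
    """Hypothetical helper: apply rules 4.1 and 4.2."""
    # Rule 4.1: barred for new sellers everywhere, and for every seller in the EU.
    if listing.category in AGE_RESTRICTED and (
        listing.seller_is_new or listing.marketplace == "EU"
    ):
        return "reject"
    # Rule 4.2: "above $500" is read as a strict bound.
    if (
        listing.category == "electronics"
        and listing.seller_is_new
        and listing.price_cents > ELECTRONICS_REVIEW_CENTS
    ):
        return "flag"
    return "pass"  # neither rule applies


print(regional_outcome(Listing("tools", "EU", False, 25_00)))  # reject
print(regional_outcome(Listing("electronics", "US", True, 650_00)))  # flag
```

Under this reading, blades and tools pass rule 4.1 only when an established seller lists them outside the EU marketplace.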
