# Community Content Policy — Northwind Media

## 1. Conduct

1.1 Personal attacks on other users, authors, or any other named individual are removed.

1.2 Profanity in news comments is removed; profanity in forums is flagged for moderator review instead.

## 2. Privacy

2.1 Content exposing anyone's personal information (addresses, phone numbers, emails, account numbers) is removed.

## 3. Spam and promotion

3.1 Content that is primarily promotional is removed.

3.2 Links posted by new accounts are flagged for review before publication.

## 4. Reviews

4.1 A product review that shows signs of undisclosed payment or incentives is flagged for review.
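Rules 1.1 through 4.1 can be sketched as a mapping from detected signals to an action. This is a minimal illustration, assuming each signal (profanity, personal information, and so on) has already been detected elsewhere. The names `Action`, `Submission`, `decide`, and the surface labels are hypothetical. Two behaviors are assumptions rather than policy text: removal takes precedence over flagging when several rules match, and content that matches no rule is allowed.

```python
from dataclasses import dataclass
from enum import IntEnum


class Action(IntEnum):
    """Hypothetical actions. Assumption: a higher value wins when rules overlap."""

    ALLOW = 0
    FLAG = 1
    REMOVE = 2


@dataclass(frozen=True)
class Submission:
    """Hypothetical record of signals assumed to be detected upstream."""

    surface: str  # hypothetical labels: "news_comment", "forum", "product_review"
    personal_attack: bool = False
    profanity: bool = False
    personal_info: bool = False
    primarily_promotional: bool = False
    has_link: bool = False
    new_account: bool = False
    undisclosed_incentive: bool = False


def decide(item: Submission) -> tuple[Action, list[str]]:
    """Return the strictest matching action and the IDs of all matching rules."""
    hits: list[tuple[str, Action]] = []

    if item.personal_attack:
        hits.append(("1.1", Action.REMOVE))
    # Rule 1.2 names only news comments and forums; other surfaces do not match.
    if item.profanity and item.surface == "news_comment":
        hits.append(("1.2", Action.REMOVE))
    elif item.profanity and item.surface == "forum":
        hits.append(("1.2", Action.FLAG))
    if item.personal_info:
        hits.append(("2.1", Action.REMOVE))
    if item.primarily_promotional:
        hits.append(("3.1", Action.REMOVE))
    if item.has_link and item.new_account:
        hits.append(("3.2", Action.FLAG))
    if item.undisclosed_incentive and item.surface == "product_review":
        hits.append(("4.1", Action.FLAG))

    # Assumption: content that matches no rule is allowed.
    action = max((matched for _, matched in hits), default=Action.ALLOW)
    return action, [rule for rule, _ in hits]
```

For example, under these assumptions a forum post containing both profanity and a phone number matches rules 1.2 and 2.1, and is removed rather than flagged.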
