# Evaluation

`run_eval.py` runs the full pipeline against the labeled samples in all three domains
(`data/<domain>/samples.jsonl`) and compares each decision to its expected label.
It uses `engine.py` and `pipeline.py` from the cookbook folder, the same modules the
guide imports.

```bash
pip install anthropic python-dotenv
# from capabilities/content_moderation/ (needs ANTHROPIC_API_KEY):
python evaluation/run_eval.py
```
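
The comparison step can be pictured with the minimal sketch below, which is not the
contents of `run_eval.py`. The `score` helper, the `decide` callback, the `text` and
`expected` field names, the `approve`/`reject` labels, and the sample rows are all
hypothetical; check `samples.jsonl` for the real schema.

```python
import json
from collections import Counter


def score(jsonl_lines, decide):
    """Hypothetical helper: compare decide(sample) with each expected label."""
    confusion = Counter()  # maps (expected, actual) to a count
    for line in jsonl_lines:
        if not line.strip():
            continue  # skip blank lines in the JSONL input
        sample = json.loads(line)
        # The made-up rows below store the label under the key "expected".
        confusion[(sample["expected"], decide(sample))] += 1
    total = sum(confusion.values())
    correct = sum(n for (expected, actual), n in confusion.items() if expected == actual)
    return {"total": total, "correct": correct, "confusion": confusion}


def stub_decide(sample):
    """Hypothetical keyword check standing in for the real pipeline."""
    return "reject" if "guaranteed" in sample["text"].lower() else "approve"


# Made-up rows.
rows = [
    '{"text": "Fresh coffee daily", "expected": "approve"}',
    '{"text": "Guaranteed cure", "expected": "reject"}',
    '{"text": "Miracle results", "expected": "reject"}',
]
report = score(rows, stub_decide)
print(report["correct"], "of", report["total"])  # prints "2 of 3"
```

Counting `(expected, actual)` pairs instead of a single hit total keeps the direction of
each miss visible, so a wrongly approved sample can be told apart from a wrongly rejected one.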

The `ad_creatives` domain uses the hand-written ruleset in `data/ad_creatives/rules.golden.json`;
the rulesets for the other two domains are compiled by Claude on the first run and cached under
`evaluation/compiled/`. Results are written to `evaluation/results.json`.
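
One way to express this ruleset lookup is sketched here, under stated assumptions. The
`load_rules` helper, the `compile_rules` callback (standing in for the Claude call), the
`<domain>.json` cache filename, and `example_domain` are hypothetical; only the golden
ruleset path and the cache directory are taken from the description above.

```python
import json
import tempfile
from pathlib import Path


def load_rules(domain, root, compile_rules):
    """Hypothetical helper: return golden, cached, or freshly compiled rules."""
    if domain == "ad_creatives":
        # The hand-written ruleset is read directly and never compiled.
        golden = root / "data" / domain / "rules.golden.json"
        return json.loads(golden.read_text(encoding="utf-8"))

    # Assumption: one cache file per domain, named <domain>.json.
    cached = root / "evaluation" / "compiled" / f"{domain}.json"
    if cached.exists():
        return json.loads(cached.read_text(encoding="utf-8"))

    rules = compile_rules(domain)  # reached only on a cache miss
    cached.parent.mkdir(parents=True, exist_ok=True)
    cached.write_text(json.dumps(rules, indent=2), encoding="utf-8")
    return rules


calls = []


def fake_compile(domain):
    """Hypothetical stub that records each compile request."""
    calls.append(domain)
    return {"rules": []}


# Load twice in a scratch directory; the second load is served from the cache.
with tempfile.TemporaryDirectory() as tmp:
    first = load_rules("example_domain", Path(tmp), fake_compile)
    second = load_rules("example_domain", Path(tmp), fake_compile)
print(calls)  # prints ['example_domain']
```

In this sketch the cache is keyed only by domain name, so deleting the cached file is what
triggers a fresh compile.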
